---
name: verify
description: Verify changes to the claude-for-msft-365-install admin scripts and commands by driving them against an isolated fake $HOME.
---

# Verifying claude-for-msft-365-install

This plugin is **admin CLI tooling**, not an app. There is nothing to build and
no server to boot. The surface is the terminal: `scripts/*.sh` on macOS,
`scripts/*.ps1` on Windows.

## Lint gate

```bash
python3 scripts/check.py           # from the REPO ROOT, not the plugin dir
bash -n claude-for-msft-365-install/scripts/<script>.sh
```

`check.py` lints every manifest and self-installs the pre-commit hook that
patch-bumps `.claude-plugin/plugin.json`. Run it before committing.
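
`bash -n` checks only its first file argument (the rest become positional
parameters), so covering every script takes a loop. A minimal sketch;
`syntax_check` is a hypothetical helper, not part of the repo:

```bash
# Hypothetical helper: syntax-check every *.sh directly under a directory.
syntax_check() {
  local rc=0 f
  for f in "$1"/*.sh; do
    # -n parses without executing; keep going so every failure is reported.
    bash -n "$f" || { echo "FAIL: $f" >&2; rc=1; }
  done
  return "$rc"
}
```

From the repo root: `syntax_check claude-for-msft-365-install/scripts`. A wrong
directory matches nothing and fails loudly rather than passing vacuously.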

## Drive the scripts against a fake $HOME

Every macOS script resolves Office paths from `$HOME`, so overriding it gives a
throwaway sandbox where you can exercise the destructive `--apply` paths
without touching real Office data.

```bash
S=<scratchpad>/sandbox
for app in Excel Word Powerpoint; do
  mkdir -p "$S/Library/Containers/com.microsoft.$app/Data/Documents/wef"
done
printf '<x/>' > "$S/Library/Containers/com.microsoft.Excel/Data/Documents/wef/aaaaaaaa-1111-1111-1111-111111111111.manifest-a.xml"

# Run these from the PLUGIN dir; HOME is overridden for each command only.
HOME=$S ./scripts/clear-addin-cache.sh                      # list
HOME=$S ./scripts/clear-addin-cache.sh --id <GUID>          # dry-run
HOME=$S ./scripts/clear-addin-cache.sh --id <GUID> --apply  # destructive
```

Seed at least **two IDs across two apps**, with **mixed upper/lowercase**. Both
properties have caught real bugs: cross-app blast radius, and a case-sensitive
glob that reported "already clear" and sent admins to a folder-wide wipe.
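
A minimal sketch of such a seed. `seed_sandbox`, `count_id`, and the
`bbbbbbbb-…` GUID are hypothetical, and the filenames are assumed to follow the
`<GUID>.manifest-a.xml` pattern of the planted file:

```bash
# Hypothetical helper: two IDs x two apps, each ID in both letter cases.
seed_sandbox() {
  local base="$1/Library/Containers" wef="Data/Documents/wef" app
  for app in Excel Word Powerpoint; do
    mkdir -p "$base/com.microsoft.$app/$wef"
  done
  local xl="$base/com.microsoft.Excel/$wef" wd="$base/com.microsoft.Word/$wef"
  # The bbbbbbbb GUID is made up for illustration.
  printf '<x/>' > "$xl/aaaaaaaa-1111-1111-1111-111111111111.manifest-a.xml"
  printf '<x/>' > "$wd/AAAAAAAA-1111-1111-1111-111111111111.manifest-a.xml"
  printf '<x/>' > "$xl/BBBBBBBB-2222-2222-2222-222222222222.manifest-b.xml"
  printf '<x/>' > "$wd/bbbbbbbb-2222-2222-2222-222222222222.manifest-b.xml"
}

# Hypothetical helper: count manifests for an ID prefix, ignoring case.
count_id() {
  find "$1" -type f -path '*/wef/*' -iname "$2*" | wc -l | tr -d ' '
}

S=$(mktemp -d)
seed_sandbox "$S"
count_id "$S" aaaaaaaa   # 2
count_id "$S" bbbbbbbb   # 2
```

After `--apply` on one ID, the other ID's count should be unchanged. The case
variants go in different apps because the default macOS filesystem is
case-insensitive, so both spellings in one folder would be the same file.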

## Prove storage is retained

The load-bearing claim of this plugin is that clearing a manifest never touches
the user's chat history. Verify it against the **real** `$HOME` by snapshotting
the manifest tree and the storage tree before and after the operation, then
diffing the snapshots:

```bash
snap() {
  for app in Excel Word Powerpoint; do
    find "$HOME/Library/Containers/com.microsoft.$app/Data/Library/WebKit/WebsiteData" \
         -type f -exec stat -f '%N %z %m' {} \; 2>/dev/null
    find "$HOME/Library/Containers/com.microsoft.$app/Data/Documents/wef" \
         -type f -exec stat -f 'WEF %N %z' {} \; 2>/dev/null
  done | sort
}
snap > before.txt;  <run the script>;  snap > after.txt;  diff before.txt after.txt
```

Manifests live in `Data/Documents/wef`; storage lives in
`Data/Library/WebKit/WebsiteData`. These are separate subtrees, so the diff
should show only the manifest you removed. **Restore any planted files and
re-diff to confirm you left the machine as you found it.**
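
To turn that expectation into a pass/fail check, a minimal sketch, assuming
the `snap` line format (manifest lines prefixed with `WEF `) and manifest
filenames that start with the GUID. `only_id_removed` is a hypothetical helper:

```bash
# Hypothetical helper: only_id_removed BEFORE AFTER GUID
only_id_removed() {
  local unexpected
  [ -f "$2" ] || { echo "missing $2" >&2; return 1; }
  # snap hides errors, so refuse a baseline with no storage lines to compare.
  grep -qv '^WEF ' "$1" || { echo "no storage in baseline" >&2; return 1; }
  # diff marks removals "<" and additions ">"; drop the expected removals.
  # Assumption: the manifest filename starts with the GUID (any case).
  unexpected=$(diff "$1" "$2" | grep '^[<>]' | grep -vi "^< WEF .*/$3" || true)
  [ -z "$unexpected" ] && return 0
  printf 'unexpected change:\n%s\n' "$unexpected" >&2
  return 1
}
```

Use it as `only_id_removed before.txt after.txt <GUID>`. A running Office app
may write to its own storage between snapshots, so quitting the apps first
should avoid false alarms.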

## Gotchas

- **The Bash tool runs zsh.** Scripts are `#!/usr/bin/env bash`; test bash-only
  behaviour (`shopt`, glob semantics) inside `bash <<'EOF' … EOF`, not inline.
- **`PRAGMA integrity_check` and `SELECT count(*)` fail on exported IndexedDB
  files** with `no such collation sequence: IDBKEY`. That is WebKit's custom
  collation, not corruption: both statements fail on the source file too.
  Verify completeness by running `SELECT sum(length(value)) FROM Records;` on
  the source and the export and comparing the totals.
- **Never claim the `.ps1` scripts work without running them on Windows.**
  macOS has no PowerShell, so a `.ps1` change verified only here is unverified.
  Run it on a real Windows host against Windows PowerShell 5.1, and always
  include a **parse check** before the behavioural ones:

  ```powershell
  $e = $null
  [System.Management.Automation.PSParser]::Tokenize(
    (Get-Content -Raw .\clear-addin-cache.ps1), [ref]$e) | Out-Null
  if ($e.Count) { $e | ForEach-Object { $_.Message } } else { 'parse ok' }
  ```

  A file can be perfectly fine on macOS and fail to parse outright on Windows
  (see the ASCII note below), so parsing is the first thing to establish.

- **`.ps1` files must be pure ASCII** (enforced by `scripts/check.py`).
  Windows PowerShell 5.1 reads a BOM-less `.ps1` as ANSI, so an em dash decodes
  to mojibake containing `"`, which terminates a string and breaks the parse.
  `clear-addin-cache.ps1` shipped broken this way and no macOS check caught it.
- **Probe the arg parser.** A value-taking `--flag` passed as the final
  argument makes `shift 2` fail, and under `set -e` the script exits 1 with
  **no output**; each such flag needs a
  `[ $# -ge 2 ]` guard.
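
For the zsh gotcha, a minimal sketch of probing bash glob semantics through a
heredoc. `glob_probe` and the file name are hypothetical:

```bash
# Hypothetical helper. The quoted 'EOF' stops the outer shell from expanding
# anything, so the body runs entirely under bash semantics.
glob_probe() {
  bash <<'EOF'
d=$(mktemp -d)
: > "$d/AAAA.xml"
shopt -s nullglob        # unmatched globs expand to nothing
m=("$d"/aaaa*); echo "default=${#m[@]}"
shopt -s nocaseglob      # match regardless of letter case
m=("$d"/aaaa*); echo "nocaseglob=${#m[@]}"
rm -r "$d"
EOF
}

glob_probe   # prints default=0, then nocaseglob=1
```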
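
For the IndexedDB gotcha, a minimal sketch of the source-versus-export
comparison, assuming the `sqlite3` CLI is on `PATH`. `records_size` and
`same_records` are hypothetical helpers:

```bash
# Hypothetical helper; assumes the sqlite3 CLI. -readonly avoids writing
# to the user's live database.
records_size() {
  sqlite3 -readonly "$1" 'SELECT sum(length(value)) FROM Records;'
}

# Hypothetical helper: same_records SOURCE EXPORT
same_records() {
  local src dst
  src=$(records_size "$1") || return 1
  dst=$(records_size "$2") || return 1
  # sum() over zero rows is NULL (empty output); do not count that as a match.
  [ -n "$src" ] && [ "$src" = "$dst" ]
}
```

Matching totals catch a truncated or partial export, but they do not prove the
values are byte-for-byte identical.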
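
For the ASCII gotcha: an em dash is `e2 80 94` in UTF-8, and, assuming the
ANSI code page is Windows-1252, byte `94` is the curly closing quote. A minimal
sketch of a quick local check; `non_ascii_bytes` is hypothetical and is not
the logic in `scripts/check.py`:

```bash
# Hypothetical helper: delete every 7-bit byte and count what is left.
non_ascii_bytes() {
  LC_ALL=C tr -d '\000-\177' < "$1" | wc -c | tr -d ' '
}

f=$(mktemp)
# \342\200\224 is the octal form of e2 80 94 (a UTF-8 em dash).
printf 'Write-Host "a \342\200\224 b"\n' > "$f"
non_ascii_bytes "$f"   # 3
```

Anything other than `0` means the file breaks the ASCII rule. A `0` does not
replace the parse check on Windows.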
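
For the arg-parser gotcha, a minimal sketch of the silent failure and the
guard. `parse_probe`, the messages, and exit code 2 are assumptions, not the
scripts' actual parser:

```bash
# Unguarded: one argument left, so shift 2 fails and set -e exits silently.
bash -c 'set -e; shift 2; echo reached' _ --id || echo "rc=$?"   # rc=1

# Hypothetical guarded parser; messages and exit code 2 are assumptions.
parse_probe() {
  bash -s -- "$@" <<'EOF'
set -e
id= apply=0
while [ $# -gt 0 ]; do
  case "$1" in
    --id)
      # Check the value exists before reading $2 or shifting past it.
      [ $# -ge 2 ] || { echo "--id needs a value" >&2; exit 2; }
      id=$2; shift 2 ;;
    --apply) apply=1; shift ;;
    *) echo "unknown argument: $1" >&2; exit 2 ;;
  esac
done
echo "id=$id apply=$apply"
EOF
}

parse_probe --id X --apply   # id=X apply=1
```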
